---
name: cowork-plugin-customizer
description: >
  Customize a Claude Code plugin for a specific organization's tools and workflows.
  Use when: customize plugin, set up plugin, configure plugin, tailor plugin, adjust plugin settings,
  customize plugin connectors, customize plugin skill, tweak plugin, modify plugin configuration.
compatibility: Requires Cowork desktop app environment with access to mounted plugin directories (mnt/.local-plugins, mnt/.plugins).
---

# Cowork Plugin Customization

Customize a plugin for a specific organization, either by setting up a generic plugin template for the first time or by refining an already-configured plugin.

> **Finding the plugin**: Run `find mnt/.local-plugins mnt/.plugins -type d -name "*<plugin-name>*"` to locate the plugin directory, then read its files to understand its structure before making changes. If you cannot find the directory, the user is likely running this conversation in a remote container. Abort and tell them: "Customizing plugins is currently only available in the desktop app's Cowork mode."
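
A minimal sketch of this lookup and its abort path. The helper name `find_plugin` is hypothetical, and it assumes the working directory contains `mnt/` and that one of the two roots may be absent.

```bash
# Hypothetical helper: print every directory whose name contains $1.
find_plugin() {
  local matches
  # Assumption: one root may be missing, so ignore find's errors and exit status.
  matches=$(find mnt/.local-plugins mnt/.plugins -type d -name "*$1*" 2>/dev/null || true)
  if [ -z "$matches" ]; then
    echo "Customizing plugins is currently only available in the desktop app's Cowork mode." >&2
    return 1
  fi
  printf '%s\n' "$matches"
}
```

The wildcard can match several directories (`coder` would also match a directory named `coder-extras`), so check which result is the plugin root before editing anything.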

## Determining the Customization Mode

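After locating the plugin, check for `~~`-prefixed placeholders: `grep -rn '~~\w' /path/to/plugin --include='*.md' --include='*.json'`. This pattern also matches Markdown strikethrough (`~~old text~~`), so confirm that the hits are real placeholders.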

> **Default rule**: If `~~` placeholders exist, default to **Generic plugin setup** unless the user explicitly asks to customize a specific part of the plugin.

**1. Generic plugin setup** — The plugin contains `~~`-prefixed placeholders. These are customization points in a template that need to be replaced with real values (e.g., `~~Jira` → `Asana`, `~~your-team-channel` → `#engineering`).

**2. Scoped customization** — No `~~` placeholders exist, and the user asked to customize a specific part of the plugin (e.g., "customize the connectors", "update the standup skill", "change the ticket tool"). Read the plugin files to find the relevant section(s) and focus only on those. Do not scan the entire plugin or present unrelated customization items.

> **Legacy `commands/` directories**: Some plugins include a `commands/` directory. The Cowork UI now presents these alongside skills as a single "Skills" concept, so treat `commands/*.md` files the same way you would `skills/*/SKILL.md` files when customizing.

**3. General customization** — No `~~` placeholders exist, and the user wants to modify the plugin broadly. Read the plugin's files to understand its current configuration, then ask the user what they'd like to change.
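
The default rule and the legacy `commands/` rule can be sketched as two small helpers. The names `choose_mode` and `find_skill_file` are hypothetical, the `yes`/`no` argument stands in for your own reading of whether the user named a specific part, and checking `skills/` before `commands/` is an assumed order.

```bash
# Hypothetical helper: $1 = plugin directory, $2 = "yes" if the user named a specific part.
choose_mode() {
  if [ "$2" = yes ]; then
    echo scoped    # an explicit, specific request overrides the default rule
  elif grep -rq --include='*.md' --include='*.json' '~~\w' "$1"; then
    echo generic   # placeholders remain, so this is a first-time setup
  else
    echo general
  fi
}

# Hypothetical helper: $1 = plugin directory, $2 = skill name.
find_skill_file() {
  local candidate
  # Assumption: prefer skills/ when both layouts define the same name.
  for candidate in "$1/skills/$2/SKILL.md" "$1/commands/$2.md"; do
    if [ -f "$candidate" ]; then
      printf '%s\n' "$candidate"
      return 0
    fi
  done
  return 1
}
```

For a request like "update the standup skill", `choose_mode /path/to/plugin yes` selects the scoped mode, and `find_skill_file /path/to/plugin standup` resolves the file in either layout.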

> **Important**: Never change the name of the plugin or skill being customized. Do not rename directories, files, or the plugin/skill name fields.
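
One way to check this rule is to record all paths and name fields before editing and compare them afterward. In this sketch, `snapshot_names` and `lost_names` are hypothetical helpers, and it assumes names live in `name:` lines of `SKILL.md` files and `"name"` lines of `plugin.json`.

```bash
# Hypothetical helper: print a sorted list of paths and name fields under $1.
snapshot_names() {
  (
    cd "$1" || exit 1
    {
      find .
      # Assumption: these two patterns cover the skill and plugin name fields.
      grep -rH --include='SKILL.md' '^name:' . || true
      grep -rH --include='plugin.json' '"name"' . || true
    } | LC_ALL=C sort
  )
}

# Hypothetical helper: print lines found in snapshot $1 but missing from snapshot $2.
lost_names() {
  LC_ALL=C comm -23 "$1" "$2"
}
```

Save one snapshot before the first edit and another before packaging. Any output from `lost_names` points to a renamed or deleted entry, while newly added files do not show up. The paths are relative, so a rename of the plugin's own root directory is not detected.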

> **Nontechnical output**: All user-facing output (todo list items, questions, summaries) must be written in plain, nontechnical language. Never mention `~~` prefixes, placeholders, or customization points to the user. Frame everything in terms of the plugin's capabilities and the organization's tools.

## Customization Workflow

### Phase 0: Gather User Intent (scoped and general customization only)

For **scoped customization** and **general customization** (not generic plugin setup), check whether the user provided free-form context alongside their request (e.g., "customize the standup skill — we do async standups in #eng-updates every morning").

- **If the user provided context**: Record it and use it to pre-fill answers in Phase 3. Do not ask questions the user has already answered.
- **If the user did not provide context**: Ask a single open-ended question using AskUserQuestion before proceeding. Keep it short and tailored to what they asked to customize, e.g., "What changes do you have in mind for the brief skill?" or "What would you like to change about how this plugin works?"

  Use their response (if any) as additional context throughout the remaining phases.

### Phase 1: Gather Context from Knowledge MCPs

Use company-internal knowledge MCPs to collect information relevant to the customization scope. See `references/search-strategies.md` for detailed query patterns by category.

**What to gather** (scope to what's relevant):

- Tool names and services the organization uses
- Organizational processes and workflows
- Team conventions (naming, statuses, estimation scales)
- Configuration values (workspace IDs, project names, team identifiers)

**Sources to search:**

1. **Chat/Slack MCPs** — tool mentions, integrations, workflow discussions
2. **Document MCPs** — onboarding docs, tool guides, setup instructions
3. **Email MCPs** — license notifications, admin emails, setup invitations

Record all findings for use in Phase 3.

### Phase 2: Create Todo List

Build a todo list of changes, scoped to the customization mode:

- **For scoped customization**: Only include items related to the specific section the user asked about.
- **For generic plugin setup**: Run `grep -rn '~~\w' /path/to/plugin --include='*.md' --include='*.json'` to find all placeholder customization points. Group them by theme.
- **For general customization**: Read the plugin files to understand the current configuration, then identify what needs to change based on the user's request.
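
For generic setup, a deduplicated count is easier to group by theme than raw `grep` output. This is a sketch: `list_placeholders` is a hypothetical name, and it captures the letters, digits, underscores, and hyphens that follow each `~~`.

```bash
# Hypothetical helper: print "<count> <placeholder>" lines, most frequent first.
list_placeholders() {
  # The match stops at the first character outside [A-Za-z0-9_-].
  grep -rhoE --include='*.md' --include='*.json' '~~[A-Za-z0-9_][A-Za-z0-9_-]*' "$1" |
    LC_ALL=C sort | uniq -c |
    LC_ALL=C sort -k1,1nr -k2 |
    awk '{ print $1, $2 }'   # drop the padding that uniq -c adds
}
```

The match stops at the first space, so read the matching lines in context before writing the todo items.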

Use user-friendly descriptions that focus on the plugin's purpose:

- **Good**: "Learn how standup prep works at Company"
- **Bad**: "Replace placeholders in skills/standup-prep/SKILL.md"

### Phase 3: Complete Todo Items

Work through each item using context from Phase 0 and Phase 1.

**If the user's free-form input (Phase 0) or knowledge MCPs (Phase 1) provided a clear answer**: Apply directly without confirmation.

**Otherwise**: Use AskUserQuestion. Don't fall back on "industry standard" defaults; if neither source gave a specific answer, ask. AskUserQuestion always includes a Skip button and a free-text input box for custom answers, so do not include `None` or `Other` as options.

**Types of changes:**

1. **Placeholder replacements** (generic setup): `~~Jira` → `Asana`, `~~your-org-channel` → `#engineering`
2. **Content updates**: Modifying instructions, skills, workflows, or references to match the organization
3. **URL pattern updates**: `tickets.example.com/your-team/123` → `app.asana.com/0/PROJECT_ID/TASK_ID`
4. **Configuration values**: Workspace IDs, project names, team identifiers

If the user doesn't know or skips the question, leave the current value unchanged (for generic setup, leave the `~~`-prefixed placeholder in place).
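
A possible sketch of one placeholder replacement, including the skip case. The helper `apply_answer` is hypothetical; it assumes an empty answer means the user skipped, that the placeholder name holds only letters, digits, underscores, and hyphens, and that the answer is a single line.

```bash
# Hypothetical helper: $1 = plugin directory, $2 = placeholder name without "~~", $3 = answer.
apply_answer() {
  local dir="$1" name="$2" value="$3" escaped file
  # Assumption: an empty answer means "skipped", so nothing changes.
  [ -n "$value" ] || return 0
  # Escape backslash, slash, and ampersand so sed inserts the value literally.
  escaped=$(printf '%s' "$value" | sed 's,[\\/&],\\&,g')
  grep -rlF --include='*.md' --include='*.json' -e "~~$name" "$dir" |
    while IFS= read -r file; do
      # The trailing group keeps ~~Jira from matching inside a longer name such as ~~Jira-board.
      sed -E "s/~~${name}([^A-Za-z0-9_-]|\$)/${escaped}\\1/g" "$file" > "$file.tmp" &&
        mv "$file.tmp" "$file"
    done
}
```

For example, `apply_answer /path/to/plugin Jira Asana` rewrites standalone `~~Jira` occurrences. The value is not JSON-escaped, so an answer containing quotes or backslashes needs a manual edit in `.json` files.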

### Phase 4: Search for Useful MCPs

After customization items have been resolved, connect MCPs for any tools that were identified or changed. See `references/mcp-servers.md` for the full workflow, category-to-keywords mapping, and config file format.

For each tool identified during customization:

1. Search the registry: `search_mcp_registry(keywords=[...])` using category keywords from `references/mcp-servers.md`, or search for the specific tool name if already known
2. If the MCP is not yet connected: call `suggest_connectors(directoryUuids=["chosen-uuid"])` and let the user complete authentication
3. Update the plugin's MCP config file (check `plugin.json` for a custom location; otherwise use `.mcp.json` at the plugin root)
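
The config lookup in step 3 might look like this sketch. The helper `mcp_config_path` is hypothetical, and it assumes the custom location is a single-line string under a key named `mcpServers`, relative to the plugin root; `references/mcp-servers.md` takes precedence on the actual format.

```bash
# Hypothetical helper: print the MCP config path for the plugin in $1.
mcp_config_path() {
  local dir="$1" manifest custom=""
  # Assumption: plugin.json sits at the root or one directory below it.
  manifest=$(find "$dir" -maxdepth 2 -type f -name plugin.json | head -n 1)
  if [ -n "$manifest" ]; then
    # Assumption: the custom location looks like "mcpServers": "./path/to/file.json".
    custom=$(sed -n 's/.*"mcpServers"[[:space:]]*:[[:space:]]*"\([^"]*\)".*/\1/p' "$manifest")
  fi
  custom=${custom#./}                              # strip a leading "./"
  printf '%s/%s\n' "$dir" "${custom:-.mcp.json}"   # fall back to the root default
}
```

If the key holds anything other than a string path, this sketch falls back to `.mcp.json`, so read `plugin.json` directly when the result looks wrong.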

Collect all MCP results and present them together in the summary output (see below) rather than one at a time during this phase.

## Packaging the Plugin

After all customizations are applied, package the plugin as a `.plugin` file for the user:

1. **Zip the plugin directory** (excluding `setup/` since it's no longer needed):
   ```bash
   cd /path/to/plugin && zip -r /tmp/plugin-name.plugin . -x "setup/*" && cp /tmp/plugin-name.plugin /path/to/outputs/plugin-name.plugin
   ```
2. **Present the file to the user** with the `.plugin` extension so they can install it directly. The file appears as a rich preview where the user can browse the plugin files and press a button to accept the customization.

> **Important**: Always create the zip in `/tmp/` first, then copy to the outputs folder. Writing directly to the outputs folder may fail due to permissions and leave behind temporary files.

> **Naming**: Use the original plugin directory name for the `.plugin` file (e.g., if the plugin directory is `coder`, the output file is `coder.plugin`). Do not rename the plugin or its files during customization; only replace placeholder values and update content.
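
The packaging steps, the `/tmp/` rule, and the naming rule can be combined as in this sketch. Both helper names (`plugin_file_name`, `package_plugin`) are hypothetical, and it assumes `zip` is installed and the outputs folder already exists.

```bash
# Hypothetical helper: derive "<directory name>.plugin" from the plugin directory $1.
plugin_file_name() {
  local abs
  abs=$(cd "$1" && pwd) || return 1   # resolve "." and trailing slashes
  printf '%s.plugin\n' "$(basename "$abs")"
}

# Hypothetical helper: $1 = plugin directory, $2 = existing outputs folder (assumed).
package_plugin() {
  local name archive
  name=$(plugin_file_name "$1") || return 1
  archive="/tmp/$name"
  rm -f "$archive"                    # start from a fresh archive
  (cd "$1" && zip -qr "$archive" . -x "setup/*") || return 1
  cp "$archive" "$2/$name"
}
```

Deriving the file name from the directory avoids a typo in the file name: `package_plugin /path/to/coder /path/to/outputs` writes `coder.plugin`.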

## Summary Output

After customization, present the user with a summary of what was learned, grouped by source:

```markdown
## From searching Slack

- You use Asana for project management
- Sprint cycles are 2 weeks

## From searching documents

- Story points use T-shirt sizes

## From your answers

- Ticket statuses are: Backlog, In Progress, In Review, Done
```

Always follow the summary with the MCPs that were connected during setup and any the user should still connect, with instructions for connecting them.

If no knowledge MCPs were available in Phase 1, and the user had to answer at least one question manually, include a note at the end:

> By the way, connecting sources like Slack or Microsoft Teams would let me find answers automatically next time you customize a plugin.

## Additional Resources

- **`references/mcp-servers.md`** — MCP discovery workflow, category-to-keywords mapping, config file locations
- **`references/search-strategies.md`** — Knowledge MCP query patterns for finding tool names and org values
- **`examples/customized-mcp.json`** — Example fully configured `.mcp.json`
