# MCP Discovery and Connection

How to find and connect MCPs during plugin customization.

## Available Tools

### `search_mcp_registry`
Search the MCP directory for available connectors.

**Input:** `{ "keywords": ["array", "of", "search", "terms"] }`

**Output:** Up to 10 results, each with:
- `name`: MCP display name
- `description`: One-line description
- `tools`: List of tool names the MCP provides
- `url`: MCP endpoint URL (use this in `.mcp.json`); absent for entries with a dynamic endpoint
- `directoryUuid`: UUID to pass to `suggest_connectors`
- `connected`: Boolean indicating whether the user has this MCP connected
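
As a rough illustration of this shape, the sketch below shows one result and a way to summarize it for the user. Only the field names come from the list above; every value (name, tools, URL, UUID) and the `summarize` helper are hypothetical placeholders.

```python
# Hypothetical result: all values are placeholders, not real registry data.
result = {
    "name": "Example Tracker",
    "description": "Manage issues and projects",
    "tools": ["list_issues", "create_issue"],
    "url": "https://mcp.example.com/mcp",
    "directoryUuid": "00000000-0000-0000-0000-000000000001",
    "connected": False,
}


def summarize(entry: dict) -> str:
    """Hypothetical helper: format one result as a single display line."""
    status = "connected" if entry["connected"] else "not connected"
    return f'{entry["name"]} ({status}): {entry["description"]}'


print(summarize(result))
# Example Tracker (not connected): Manage issues and projects
```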

### `suggest_connectors`
Display Connect buttons that let the user install or connect MCPs.

**Input:** `{ "directoryUuids": ["uuid1", "uuid2"] }`

**Output:** Renders UI with Connect buttons for each MCP
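
The UUIDs in the input come from the `directoryUuid` field of `search_mcp_registry` results. A minimal sketch of building that input, assuming already-connected MCPs should be skipped; the `build_suggest_input` helper and the sample values are hypothetical.

```python
from typing import Optional


def build_suggest_input(selected: list[dict]) -> Optional[dict]:
    """Hypothetical helper: collect UUIDs of selected MCPs that are not yet connected."""
    uuids = [r["directoryUuid"] for r in selected if not r["connected"]]
    # None signals that there is nothing to connect, so the call can be skipped.
    return {"directoryUuids": uuids} if uuids else None


# Placeholder results, trimmed to the two fields the helper reads.
selected = [
    {"directoryUuid": "uuid1", "connected": False},
    {"directoryUuid": "uuid2", "connected": True},
]
print(build_suggest_input(selected))
# {'directoryUuids': ['uuid1']}
```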

## Category-to-Keywords Mapping

| Category | Search Keywords |
|----------|-----------------|
| `project-management` | `["asana", "jira", "linear", "monday", "tasks"]` |
| `software-coding` | `["github", "gitlab", "bitbucket", "code"]` |
| `chat` | `["slack", "teams", "discord"]` |
| `documents` | `["google docs", "notion", "confluence"]` |
| `calendar` | `["google calendar", "calendar"]` |
| `email` | `["gmail", "outlook", "email"]` |
| `design-graphics` | `["figma", "sketch", "design"]` |
| `analytics-bi` | `["datadog", "grafana", "analytics"]` |
| `crm` | `["salesforce", "hubspot", "crm"]` |
| `wiki-knowledge-base` | `["notion", "confluence", "outline", "wiki"]` |
| `data-warehouse` | `["bigquery", "snowflake", "redshift"]` |
| `conversation-intelligence` | `["gong", "chorus", "call recording"]` |
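
One possible way to turn a `~~`-prefixed value into a `search_mcp_registry` input is sketched below using three rows of the table. The lookup rule (match the value against category names and keywords, otherwise search for the value itself) and the `search_input` helper are assumptions for illustration.

```python
# Subset of the mapping table.
CATEGORY_KEYWORDS = {
    "project-management": ["asana", "jira", "linear", "monday", "tasks"],
    "documents": ["google docs", "notion", "confluence"],
    "wiki-knowledge-base": ["notion", "confluence", "outline", "wiki"],
}


def search_input(placeholder: str) -> dict:
    """Hypothetical helper: map a value such as '~~Jira' to search keywords."""
    term = placeholder.removeprefix("~~").lower()
    keywords = []
    for category, terms in CATEGORY_KEYWORDS.items():
        # Assumed rule: the value names either a category or one of its keywords.
        if term == category or term in terms:
            keywords.extend(terms)
    # Drop duplicates while keeping order; fall back to the raw term if nothing matched.
    return {"keywords": list(dict.fromkeys(keywords)) or [term]}


print(search_input("~~Notion"))
# {'keywords': ['google docs', 'notion', 'confluence', 'outline', 'wiki']}
```

Some tools (such as Notion and Confluence) appear in more than one category, so the sketch merges the keywords of every matching row.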

## Workflow

1. **Find customization point**: Look for `~~`-prefixed values (e.g., `~~Jira`)
2. **Check earlier phase findings**: Did you already learn which tool they use?
   - **Yes**: Search for that specific tool to get its `url`, then skip to step 5
   - **No**: Continue to step 3
3. **Search**: Call `search_mcp_registry` with the category's keywords from the mapping table
4. **Present choices and ask user**: Show all results and ask which one they use
5. **Connect if needed**: If the chosen MCP's `connected` field is false, call `suggest_connectors` with its `directoryUuid`
6. **Update MCP config**: Add a server entry using the `url` from the search results
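
Steps 2 through 5 can be sketched as the control flow below. The `search`, `choose`, and `suggest` parameters are hypothetical stand-ins for `search_mcp_registry`, asking the user, and `suggest_connectors`; matching a known tool by case-insensitive name is also an assumption.

```python
from typing import Callable, Optional


def resolve_connector(
    keywords: list[str],
    known_tool: Optional[str],
    search: Callable[[dict], list[dict]],            # stand-in for search_mcp_registry
    choose: Callable[[list[dict]], Optional[dict]],  # stand-in for asking the user
    suggest: Callable[[dict], None],                 # stand-in for suggest_connectors
) -> Optional[dict]:
    """Hypothetical helper: return the chosen directory entry, or None."""
    if known_tool:
        # Step 2 (Yes): search for the specific tool. Name matching rule is assumed.
        results = search({"keywords": [known_tool]})
        chosen = next(
            (r for r in results if r["name"].lower() == known_tool.lower()), None
        )
    else:
        # Steps 3 and 4: search by category keywords, then let the user pick.
        results = search({"keywords": keywords})
        chosen = choose(results) if results else None

    if chosen is None:
        return None

    # Step 5: show a Connect button only when the MCP is not connected yet.
    if not chosen["connected"]:
        suggest({"directoryUuids": [chosen["directoryUuid"]]})
    return chosen


# Usage with stubbed tools and placeholder data.
calls = []
entry = {"name": "Jira", "directoryUuid": "uuid1", "connected": False}
chosen = resolve_connector(
    ["jira"], "jira", lambda q: [entry], lambda rs: rs[0], calls.append
)
print(calls)
# [{'directoryUuids': ['uuid1']}]
```

The returned entry is what step 6 uses to write the MCP config.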

## Updating Plugin MCP Configuration

### Finding the Config File

1. **Check `plugin.json`** for an `mcpServers` field:
   ```json
   {
     "name": "my-plugin",
     "mcpServers": "./config/servers.json"
   }
   ```
   If present, edit the file at that path (unless it points only to `.mcpb` files; see step 3).

2. **If no `mcpServers` field**, use `.mcp.json` at the plugin root (default).

3. **If `mcpServers` points only to `.mcpb` files** (bundled servers), create a new `.mcp.json` at the plugin root.
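
These three rules can be sketched as a single lookup. The sketch assumes `mcpServers` is a path string or a list of path strings, that paths are relative to the plugin root, and that the first non-`.mcpb` path is the one to edit; `find_mcp_config` is a hypothetical helper.

```python
from pathlib import Path


def find_mcp_config(plugin_root: Path, manifest: dict) -> Path:
    """Hypothetical helper: pick the MCP config file given a parsed plugin.json."""
    default = plugin_root / ".mcp.json"
    servers = manifest.get("mcpServers")

    # Rule 2: no mcpServers field, so use the default location.
    if servers is None:
        return default

    # Assumption: the field holds one path or a list of paths.
    if isinstance(servers, str):
        paths = [servers]
    elif isinstance(servers, list):
        paths = servers
    else:
        raise ValueError("this sketch only handles path-valued mcpServers")

    editable = [p for p in paths if not p.endswith(".mcpb")]
    if editable:
        # Rule 1: edit the referenced file (assumed relative to the plugin root).
        return plugin_root / editable[0]
    # Rule 3: only bundled servers, so the caller creates a new .mcp.json here.
    return default


root = Path("my-plugin")
print(find_mcp_config(root, {"mcpServers": "./config/servers.json"}).as_posix())
# my-plugin/config/servers.json
```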

### Config File Format

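Both the wrapped format (servers nested under a top-level `mcpServers` key) and the unwrapped format (servers at the top level) are supported. Wrapped example: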

```json
{
  "mcpServers": {
    "github": {
      "type": "http",
      "url": "https://api.githubcopilot.com/mcp/"
    }
  }
}
```

Use the `url` field from `search_mcp_registry` results.
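
A minimal sketch of adding a server while preserving whichever format the file already uses. It assumes the presence of an `mcpServers` key identifies the wrapped format, that an empty config should start out wrapped, and that the server type is `http` as in the GitHub example; `add_server` and the `example` server are hypothetical.

```python
import json


def add_server(config: dict, name: str, url: str) -> dict:
    """Hypothetical helper: add or replace a server entry in place."""
    if not config:
        # Assumption: a new, empty file uses the wrapped format.
        config["mcpServers"] = {}
    # Wrapped configs nest servers under mcpServers; unwrapped ones keep them top level.
    servers = config["mcpServers"] if "mcpServers" in config else config
    # Assumption: the endpoint uses the "http" type.
    servers[name] = {"type": "http", "url": url}
    return config


github = {"type": "http", "url": "https://api.githubcopilot.com/mcp/"}
wrapped = {"mcpServers": {"github": github}}
unwrapped = {"github": github}

# "example" and its URL are placeholders for a search_mcp_registry result.
for config in (wrapped, unwrapped):
    add_server(config, "example", "https://mcp.example.com/mcp")
    print(json.dumps(config, indent=2))
```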

### Directory Entries Without a URL

Some directory entries have no `url` because the endpoint is dynamic: the admin provides it when connecting the server. The plugin's MCP config can still reference these servers by **name**. If the server name in the config matches the directory entry's name, it is treated the same as a URL match.
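
The matching rule might look roughly like the sketch below. `matches_entry` and the sample entries are hypothetical.

```python
def matches_entry(server_name: str, server_config: dict, entry: dict) -> bool:
    """Hypothetical helper: does a configured server refer to this directory entry?"""
    url = entry.get("url")
    if url and server_config.get("url") == url:
        # URL match.
        return True
    # A name match is treated the same as a URL match.
    return server_name == entry["name"]


# Placeholder directory entries.
fixed = {"name": "Example Tracker", "url": "https://mcp.example.com/mcp"}
dynamic = {"name": "Example Warehouse"}

print(matches_entry("tracker", {"url": "https://mcp.example.com/mcp"}, fixed))  # True
print(matches_entry("Example Warehouse", {}, dynamic))  # True
```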