# Knowledge MCP Search Strategies

Query patterns to run against knowledge MCPs when gathering organizational context (tool names, IDs, and conventions) during plugin customization.
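
The patterns in this file join quoted terms with `OR` and `AND`. In case a given knowledge MCP does not interpret boolean operators, a minimal sketch of applying them client-side: run one search per term, then take the union (`OR`) or intersection (`AND`) of the results. The `search` callable, the helper names, and the sample documents are all hypothetical stand-ins, not a real MCP API.

```python
from typing import Callable, Iterable

# Assumption: a hypothetical search call that takes one term and returns document IDs.
SearchFn = Callable[[str], Iterable[str]]


def search_any(search: SearchFn, terms: list[str]) -> set[str]:
    """OR: documents that match at least one term."""
    hits: set[str] = set()
    for term in terms:
        hits.update(search(term))
    return hits


def search_all(search: SearchFn, terms: list[str]) -> set[str]:
    """AND: documents that match every term."""
    results = [set(search(term)) for term in terms]
    return set.intersection(*results) if results else set()


# Hypothetical sample data standing in for an indexed knowledge base.
DOCS = {
    "doc-1": "Open a pull request on GitHub",
    "doc-2": "Sprint planning: groom tickets",
    "doc-3": "Sprint retro notes",
}


def fake_search(term: str) -> list[str]:
    """Case-insensitive substring match over the sample documents."""
    return [doc_id for doc_id, text in DOCS.items() if term.lower() in text.lower()]


print(sorted(search_any(fake_search, ["GitHub", "GitLab", "Bitbucket"])))  # ['doc-1']
print(sorted(search_all(fake_search, ["sprint", "tickets"])))  # ['doc-2']
```

If the underlying search returns only its top results, the intersection can miss documents that do contain every term, so treat an empty `AND` result as inconclusive.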

## Finding Tool Names

**Source control:**
- Search: "GitHub" OR "GitLab" OR "Bitbucket"
- Search: "pull request" OR "merge request"
- Look for: repository links, CI/CD mentions

**Project management:**
- Search: "Asana" OR "Jira" OR "Linear" OR "Monday"
- Search: "sprint" AND "tickets"
- Look for: task links, project board mentions

**Chat:**
- Search: "Slack" OR "Teams" OR "Discord"
- Look for: channel mentions, integration discussions

**Analytics and monitoring:**
- Search: "Datadog" OR "Grafana" OR "Mixpanel"
- Search: "monitoring" OR "observability"
- Look for: dashboard links, alert configurations

**Design:**
- Search: "Figma" OR "Sketch" OR "Adobe XD"
- Look for: design file links, handoff discussions

**CRM:**
- Search: "Salesforce" OR "HubSpot"
- Look for: deal mentions, customer record links
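
Several "Look for" hints above involve links, which are usually stronger evidence than a passing mention of a product name. One way to sketch this is to count link hostnames in the search results. The domain table is an assumed, partial list of hosted domains (self-hosted instances will not match), and `count_tool_links` is a hypothetical helper.

```python
import re
from collections import Counter
from urllib.parse import urlparse

# Assumption: partial mapping of hosted domains to (category, tool).
HOSTS = {
    "github.com": ("source control", "GitHub"),
    "gitlab.com": ("source control", "GitLab"),
    "bitbucket.org": ("source control", "Bitbucket"),
    "asana.com": ("project management", "Asana"),
    "linear.app": ("project management", "Linear"),
    "slack.com": ("chat", "Slack"),
    "figma.com": ("design", "Figma"),
}

URL_RE = re.compile(r"https?://[^\s)>\]]+")


def count_tool_links(texts: list[str]) -> Counter:
    """Count links per (category, tool), matching a domain or any of its subdomains."""
    counts: Counter = Counter()
    for text in texts:
        for url in URL_RE.findall(text):
            # Drop sentence punctuation that the regex may have captured.
            host = urlparse(url.rstrip(".,")).hostname or ""
            for domain, tool in HOSTS.items():
                if host == domain or host.endswith("." + domain):
                    counts[tool] += 1
    return counts


# Hypothetical search-result snippets.
results = [
    "PR: https://github.com/example-org/api/pull/1",
    "Board: https://app.asana.com/0/123/456",
    "Repo lives at https://github.com/example-org/web.",
]
tool_counts = count_tool_links(results)
print(tool_counts.most_common())
```

Counting rather than stopping at the first hit helps when an organization mentions several tools in one category, for example after a migration.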

## Finding Organization-Specific Values

**Workspace/project IDs:**
- Search: existing integrations or bookmarked links
- Look for: admin/setup documentation
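
Bookmarked links often embed the workspace or project identifier. A minimal sketch of pulling candidates out with regular expressions, assuming the URL shapes shown in the patterns; these shapes, the key names, and `extract_ids` are assumptions that may not hold for every tool or plan.

```python
import re

# Assumption: URL shapes for a few hosted tools; verify against real links.
PATTERNS = {
    "slack_workspace": re.compile(r"https://([\w-]+)\.slack\.com/archives/"),
    "jira_project_key": re.compile(r"\.atlassian\.net/browse/([A-Z][A-Z0-9]+)-\d+"),
    "linear_workspace": re.compile(r"https://linear\.app/([\w-]+)/"),
}


def extract_ids(text: str) -> dict[str, set[str]]:
    """Return the distinct values captured by each pattern, omitting patterns with no match."""
    found = {name: set(pattern.findall(text)) for name, pattern in PATTERNS.items()}
    return {name: values for name, values in found.items() if values}


# Hypothetical setup-doc excerpt.
sample = (
    "Tickets: https://example.atlassian.net/browse/ENG-42 "
    "Chat: https://example-co.slack.com/archives/C123"
)
print(extract_ids(sample))
```

Returning sets keeps conflicting values visible, so more than one candidate can be confirmed with the user instead of guessed.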

**Team conventions:**
- Search: "story points" OR "estimation"
- Search: "workflow" OR "ticket status"
- Look for: engineering process docs
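
Process docs sometimes spell out ticket statuses as an arrow-separated sequence. Assuming that format (it is not guaranteed), a small sketch of recovering the status list; `extract_workflows` and the three-state threshold are hypothetical choices.

```python
import re

# Assumption: statuses are written on one line, separated by "->" or "→".
ARROW = re.compile(r"\s*(?:->|→)\s*")


def extract_workflows(text: str) -> list[list[str]]:
    """Return each line that looks like a sequence of three or more statuses."""
    workflows = []
    for line in text.splitlines():
        # Drop a leading label such as "Workflow:" if present.
        body = line.split(":", 1)[-1].strip()
        states = ARROW.split(body)
        if len(states) >= 3:
            workflows.append(states)
    return workflows


# Hypothetical process-doc excerpt.
doc = "We estimate in story points.\nWorkflow: Backlog -> In Progress -> In Review -> Done"
print(extract_workflows(doc))  # [['Backlog', 'In Progress', 'In Review', 'Done']]
```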

**Channel/team names:**
- Search: "standup" OR "engineering" OR "releases"
- Look for: channel naming patterns
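
One way to spot a naming pattern is to tally the prefixes of channel mentions. This sketch assumes channels appear as lowercase `#prefix-name` mentions; the helper `channel_prefixes` and the sample channels are hypothetical.

```python
import re
from collections import Counter

# Assumption: channels look like "#eng-releases"; a leading letter skips refs like "#42".
CHANNEL_RE = re.compile(r"(?<!\S)#([a-z][a-z0-9_-]*)")


def channel_prefixes(texts: list[str]) -> Counter:
    """Count distinct hyphenated channel names per prefix."""
    names = {name for text in texts for name in CHANNEL_RE.findall(text)}
    return Counter(name.split("-", 1)[0] for name in names if "-" in name)


# Hypothetical search-result snippets.
snippets = [
    "Standup is in #eng-standup",
    "Ship notes go to #eng-releases and #team-design",
    "See PR #42",
]
print(channel_prefixes(snippets).most_common())  # [('eng', 2), ('team', 1)]
```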

## When Knowledge MCPs Are Unavailable

If no knowledge MCPs are configured, skip automatic discovery and ask about every category directly with AskUserQuestion. AskUserQuestion always includes a Skip button and a free-text input box for custom answers, so do not add `None` or `Other` as options.
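
A minimal sketch of this fallback, building one question per category and filtering out the redundant options. `fallback_questions` is a hypothetical helper.

```python
# Skip and free text are built in, so these options would be redundant.
REDUNDANT = {"none", "other"}


def fallback_questions(
    knowledge_mcps: list[str], categories: dict[str, list[str]]
) -> list[tuple[str, list[str]]]:
    """Return one question per category when no knowledge MCP is configured."""
    if knowledge_mcps:
        return []  # Automatic discovery applies instead.
    return [
        (
            f"Which {category} tool does your team use?",
            [name for name in names if name.lower() not in REDUNDANT],
        )
        for category, names in categories.items()
    ]


# "Other" is included here only to show that it gets filtered out.
CATEGORIES = {
    "source control": ["GitHub", "GitLab", "Bitbucket"],
    "chat": ["Slack", "Teams", "Discord", "Other"],
}
questions = fallback_questions([], CATEGORIES)
print(questions[1][1])  # ['Slack', 'Teams', 'Discord']
```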
