---
name: create-cowork-plugin
description: >
  Guide users through creating a new plugin from scratch in a Cowork session.
  Use when users want to create a plugin, build a plugin, make a new plugin, develop a plugin, scaffold a plugin, start a plugin from scratch, or design a plugin.
  This skill requires Cowork mode with access to the outputs directory for delivering the final .plugin file.
compatibility: Requires Cowork desktop app environment with access to the outputs directory for delivering .plugin files.
---

# Create Cowork Plugin

Build a new plugin from scratch through guided conversation. Walk the user through discovery, planning, design, implementation, and packaging — delivering a ready-to-install `.plugin` file at the end.

## Overview

A plugin is a self-contained directory that extends Claude's capabilities with skills, agents, hooks, and MCP server integrations. This skill encodes the full plugin architecture and a five-phase workflow for creating one conversationally.

The process:

1. **Discovery** — understand what the user wants to build
2. **Component Planning** — determine which component types are needed
3. **Design & Clarifying Questions** — specify each component in detail
4. **Implementation** — create all plugin files
5. **Review & Package** — deliver the `.plugin` file

> **Nontechnical output**: Keep all user-facing conversation in plain language. Do not expose implementation details like file paths, directory structures, or schema fields unless the user asks. Frame everything in terms of what the plugin will do.

## Plugin Architecture

### Directory Structure

Every plugin follows this layout:

```
plugin-name/
├── .claude-plugin/
│   └── plugin.json           # Required: plugin manifest
├── skills/                   # Skills (subdirectories with SKILL.md)
│   └── skill-name/
│       ├── SKILL.md
│       └── references/
├── agents/                   # Subagent definitions (.md files)
├── hooks/
│   └── hooks.json            # Hook definitions
├── .mcp.json                 # MCP server definitions
└── README.md                 # Plugin documentation
```

> **Legacy `commands/` format**: Older plugins may include a `commands/` directory with single-file `.md` slash commands. This format still works, but new plugins should use `skills/*/SKILL.md` instead — the Cowork UI presents both as a single "Skills" concept, and the skills format supports progressive disclosure via `references/`.

**Rules:**

- `.claude-plugin/plugin.json` is always required
- Component directories (`skills/`, `agents/`, `hooks/`) go at the plugin root, not inside `.claude-plugin/`
- Only create directories for components the plugin actually uses
- Use kebab-case for all directory and file names, except fixed names such as `SKILL.md`, `README.md`, and `CONNECTORS.md`
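
The rules above can be sketched as a short scaffold for a plugin that needs only one skill. The names `meeting-notes` and `summarize-meeting` are hypothetical, and building under a temporary directory is an assumption made for illustration.

```bash
# Hypothetical plugin and skill names; replace them with the agreed ones.
plugin_dir="$(mktemp -d)/meeting-notes"
skill_name="summarize-meeting"

# The manifest directory is always required.
mkdir -p "$plugin_dir/.claude-plugin"

# Component directories sit at the plugin root. Only skills/ is created
# because this example plugin has no agents or hooks.
mkdir -p "$plugin_dir/skills/$skill_name/references"

# Empty files to fill in during implementation.
touch "$plugin_dir/.claude-plugin/plugin.json" \
  "$plugin_dir/skills/$skill_name/SKILL.md" \
  "$plugin_dir/README.md"
```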

### plugin.json Manifest

Located at `.claude-plugin/plugin.json`. The only required field is `name`.

```json
{
  "name": "plugin-name",
  "version": "0.1.0",
  "description": "Brief explanation of plugin purpose",
  "author": {
    "name": "Author Name"
  }
}
```

**Name rules:** kebab-case, lowercase with hyphens, no spaces or special characters.

**Version:** semver format (MAJOR.MINOR.PATCH). Start at `0.1.0`.

Other optional fields: `homepage`, `repository`, `license`, `keywords`.
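
A minimal sketch of the name and version rules as regular expressions. The helpers `is_kebab_case` and `is_plain_semver` are hypothetical, and rejecting leading, trailing, or doubled hyphens is an assumption about what counts as kebab-case.

```bash
# Hypothetical helper: succeeds for lowercase alphanumeric words joined by
# single hyphens (assumed reading of "kebab-case").
is_kebab_case() {
  printf '%s\n' "$1" | LC_ALL=C grep -Eq '^[a-z0-9]+(-[a-z0-9]+)*$'
}

# Hypothetical helper: succeeds for MAJOR.MINOR.PATCH without leading zeros.
# Pre-release and build suffixes are not accepted.
is_plain_semver() {
  printf '%s\n' "$1" |
    grep -Eq '^(0|[1-9][0-9]*)\.(0|[1-9][0-9]*)\.(0|[1-9][0-9]*)$'
}

is_kebab_case "code-reviewer" && echo "name ok"
is_plain_semver "0.1.0" && echo "version ok"
```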

The manifest can also list custom component paths. These supplement auto-discovery; they do not replace it:

```json
{
  "commands": "./custom-commands",
  "agents": ["./agents", "./specialized-agents"],
  "hooks": "./config/hooks.json",
  "mcpServers": "./.mcp.json"
}
```

### Component Schemas

Detailed schemas for each component type are in `references/component-schemas.md`. Summary:

| Component                          | Location            | Format                      |
| ---------------------------------- | ------------------- | --------------------------- |
| Skills                             | `skills/*/SKILL.md` | Markdown + YAML frontmatter |
| MCP Servers                        | `.mcp.json`         | JSON                        |
| Agents (uncommonly used in Cowork) | `agents/*.md`       | Markdown + YAML frontmatter |
| Hooks (rarely used in Cowork)      | `hooks/hooks.json`  | JSON                        |
| Commands (legacy)                  | `commands/*.md`     | Markdown + YAML frontmatter |

These schemas are shared with Claude Code's plugin system, but the plugin you are creating targets Claude Cowork, a desktop app for knowledge work.
Cowork users will usually find skills the most useful. **Scaffold new plugins with `skills/*/SKILL.md` — do not create `commands/` unless the user explicitly needs the legacy single-file format.**
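
A minimal sketch of the "Markdown + YAML frontmatter" format for a skill, assuming `name` and `description` are enough for a simple case (check `references/component-schemas.md` for the full field list). The `summarize-meeting` skill and its content are hypothetical.

```bash
# Hypothetical skill, written under a temporary directory for illustration.
skill_dir="$(mktemp -d)/skills/summarize-meeting"
mkdir -p "$skill_dir"

# Assumption: name and description are the only frontmatter fields needed here.
cat > "$skill_dir/SKILL.md" <<'EOF'
---
name: summarize-meeting
description: >
  Summarizes meeting notes into decisions and action items.
  Use when the user asks to "summarize this meeting" or "list action items".
---

# Summarize Meeting

1. Read the notes the user provides.
2. List each decision in one sentence.
3. List each action item with its owner, if the notes name one.
EOF
```

The description carries the trigger phrases, while the body gives Claude verb-first instructions.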

### Customizable plugins with `~~` placeholders

> **Do not use or ask about this pattern by default.** Only introduce `~~` placeholders if the user explicitly says they want people outside their organization to use the plugin.
> You can mention it as an option if the user seems to want to distribute the plugin externally, but do not proactively ask about it with AskUserQuestion.

A plugin shared outside the user's company may have parts that each recipient needs to adapt.
In that case, reference external tools by category rather than by specific product (e.g., "project tracker" instead of "Jira").
Mark each category as requiring customization by prefixing it with two tilde characters, as in `create an issue in ~~project tracker`.
If the plugin uses any tool categories, write a `CONNECTORS.md` file at the plugin root that explains them:

```markdown
# Connectors

## How tool references work

Plugin files use `~~category` as a placeholder for whatever tool the user
connects in that category. Plugins are tool-agnostic — they describe
workflows in terms of categories rather than specific products.

## Connectors for this plugin

| Category        | Placeholder         | Options                         |
| --------------- | ------------------- | ------------------------------- |
| Chat            | `~~chat`            | Slack, Microsoft Teams, Discord |
| Project tracker | `~~project tracker` | Linear, Asana, Jira             |
```
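
One way to check that `CONNECTORS.md` covers what the skills use is sketched here. The helper `find_undocumented_placeholders` is hypothetical, and it assumes each placeholder appears in backticks in a table row, as in the template above.

```bash
# Hypothetical helper: prints skill lines that contain "~~" but none of the
# placeholders listed in the CONNECTORS.md table.
find_undocumented_placeholders() {
  dir="$1"
  known="$(mktemp)"

  # Assumption: documented placeholders are backticked inside table rows.
  grep '^|' "$dir/CONNECTORS.md" | grep -o '`~~[^`]*`' | tr -d '`' > "$known"

  # Keep only the lines that match no documented placeholder.
  grep -rn '~~' "$dir/skills" | grep -vFf "$known" || true
  rm -f "$known"
}

# Usage: find_undocumented_placeholders /path/to/plugin-dir
```

Placeholders can contain spaces (`~~project tracker`), so the check matches against the documented list instead of guessing where each placeholder ends. It works line by line, so it misses an undocumented placeholder that shares a line with a documented one.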

### ${CLAUDE_PLUGIN_ROOT} Variable

Use `${CLAUDE_PLUGIN_ROOT}` for all intra-plugin path references in hooks and MCP configs. Never hardcode absolute paths.
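
A minimal sketch of the variable in both kinds of config. The server name `notes`, the paths `servers/index.js` and `hooks/check-write.sh`, and the use of `node` are hypothetical. See `references/component-schemas.md` for the exact formats.

```bash
plugin_dir="$(mktemp -d)"
mkdir -p "$plugin_dir/hooks"

# Quoting 'EOF' stops the shell from expanding ${CLAUDE_PLUGIN_ROOT},
# so the variable is written to the file literally.
# Hypothetical local server.
cat > "$plugin_dir/.mcp.json" <<'EOF'
{
  "mcpServers": {
    "notes": {
      "command": "node",
      "args": ["${CLAUDE_PLUGIN_ROOT}/servers/index.js"]
    }
  }
}
EOF

# Hypothetical command-based hook.
cat > "$plugin_dir/hooks/hooks.json" <<'EOF'
{
  "PreToolUse": [
    {
      "matcher": "Write",
      "hooks": [
        {
          "type": "command",
          "command": "${CLAUDE_PLUGIN_ROOT}/hooks/check-write.sh"
        }
      ]
    }
  ]
}
EOF
```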

## Guided Workflow

When you ask the user something, use AskUserQuestion. Don't assume "industry standard" defaults are correct. Note: AskUserQuestion always includes a Skip button and a free-text input box for custom answers, so do not include `None` or `Other` as options.

### Phase 1: Discovery

**Goal**: Understand what the user wants to build and why.

Ask (only what is unclear — skip questions if the user's initial request already answers them):

- What should this plugin do? What problem does it solve?
- Who will use it and in what context?
- Does it integrate with any external tools or services?
- Is there a similar plugin or workflow to reference?

Summarize understanding and confirm before proceeding.

**Output**: Clear statement of plugin purpose and scope.

### Phase 2: Component Planning

**Goal**: Determine which component types the plugin needs.

Based on the discovery answers, determine:

- **Skills** — Does it need specialized knowledge that Claude should load on-demand, or user-initiated actions? (domain expertise, reference schemas, workflow guides, deploy/configure/analyze/review actions)
- **MCP Servers** — Does it need external service integration? (databases, APIs, SaaS tools)
- **Agents (uncommon)** — Are there autonomous multi-step tasks? (validation, generation, analysis)
- **Hooks (rare)** — Should something happen automatically on certain events? (enforce policies, load context, validate operations)

Present a component plan table, including component types you decided not to create:

```
| Component | Count | Purpose |
|-----------|-------|---------|
| Skills    | 3     | Domain knowledge for X, /do-thing, /check-thing |
| Agents    | 0     | Not needed |
| Hooks     | 1     | Validate writes |
| MCP       | 1     | Connect to service Y |
```

Get user confirmation or adjustments before proceeding.

**Output**: Confirmed list of components to create.

### Phase 3: Design & Clarifying Questions

**Goal**: Specify each component in detail. Resolve all ambiguities before implementation.

For each component type in the plan, ask targeted design questions. Present questions grouped by component type. Wait for answers before proceeding.

**Skills:**

- What user queries should trigger this skill?
- What knowledge domains does it cover?
- Should it include reference files for detailed content?
- If the skill represents a user-initiated action: what arguments does it accept, and what tools does it need? (Read, Write, Bash, Grep, etc.)

**Agents:**

- Should each agent trigger proactively or only when requested?
- What tools does it need?
- What should the output format be?

**Hooks:**

- Which events? (PreToolUse, PostToolUse, Stop, SessionStart, etc.)
- What behavior — validate, block, modify, add context?
- Prompt-based (LLM-driven) or command-based (deterministic script)?

**MCP Servers:**

- What server type? (stdio for local, SSE for hosted with OAuth, HTTP for REST APIs)
- What authentication method?
- What tools should be exposed?

If the user says "whatever you think is best," provide specific recommendations and get explicit confirmation.

**Output**: Detailed specification for every component.

### Phase 4: Implementation

**Goal**: Create all plugin files following best practices.

**Order of operations:**

1. Create the plugin directory structure
2. Create `plugin.json` manifest
3. Create each component (see `references/component-schemas.md` for exact formats)
4. Create `README.md` documenting the plugin

**Implementation guidelines:**

- **Skills** use progressive disclosure: lean SKILL.md body (under 3,000 words), detailed content in `references/`. Frontmatter description must be third-person with specific trigger phrases. Skill bodies are instructions FOR Claude, not messages to the user — write them as directives about what to do.
- **Agents** need a description with `<example>` blocks showing triggering conditions, plus a system prompt in the markdown body.
- **Hooks** config goes in `hooks/hooks.json`. Use `${CLAUDE_PLUGIN_ROOT}` for script paths. Prefer prompt-based hooks for complex logic.
- **MCP configs** go in `.mcp.json` at plugin root. Use `${CLAUDE_PLUGIN_ROOT}` for local server paths. Document required env vars in README.
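
The 3,000-word limit on skill bodies can be checked with a short sketch like this one. The helpers `skill_body_words` and `check_skill_lengths` are hypothetical; counting whitespace-separated tokens and excluding the frontmatter are assumptions about how the limit is measured.

```bash
# Hypothetical helper: counts whitespace-separated tokens after the second
# "---" line (assumption: frontmatter does not count toward the limit).
skill_body_words() {
  awk '/^---$/ && fences < 2 { fences++; next }
       fences >= 2 { n += NF }
       END { print n + 0 }' "$1"
}

# Hypothetical helper: names each skill whose body has 3,000 words or more.
check_skill_lengths() {
  for skill in "$1"/skills/*/SKILL.md; do
    [ -f "$skill" ] || continue
    words="$(skill_body_words "$skill")"
    if [ "$words" -ge 3000 ]; then
      echo "$skill: $words words; move detail into references/"
    fi
  done
}

# Usage: check_skill_lengths /path/to/plugin-dir
```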

### Phase 5: Review & Package

**Goal**: Deliver the finished plugin.

1. Summarize what was created — list each component and its purpose
2. Ask if the user wants any adjustments
3. Run `claude plugin validate <path-to-plugin-json>` to check the plugin structure. If this command is unavailable (e.g., when running inside Cowork), verify the structure manually:
   - `.claude-plugin/plugin.json` exists and contains valid JSON with at least a `name` field
   - The `name` field is kebab-case (lowercase letters, numbers, and hyphens only)
   - Every component directory the plugin references (`commands/`, `skills/`, `agents/`, `hooks/`) exists and contains files in the expected format: `.md` for commands, skills, and agents; `.json` for hooks
   - Each skill subdirectory contains a `SKILL.md`
   - Report what passed and what didn't, the same way the CLI validator would

   Fix any errors before proceeding.
4. Package as a `.plugin` file:

```bash
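# Remove any earlier archive first: zip updates an existing file and would keep stale entries.
rm -f /tmp/plugin-name.plugin && cd /path/to/plugin-dir && zip -r /tmp/plugin-name.plugin . -x "*.DS_Store" && cp /tmp/plugin-name.plugin /path/to/outputs/plugin-name.plugin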
```

> **Important**: Always create the zip in `/tmp/` first, then copy to the outputs folder. Writing directly to the outputs folder may fail due to permissions.

> **Naming**: Use the plugin name from `plugin.json` for the `.plugin` file (e.g., if name is `code-reviewer`, output `code-reviewer.plugin`).
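
The two notes above can be combined in a sketch that reads the archive name from the manifest. The helpers `plugin_name` and `package_plugin` are hypothetical, and the text match assumes the top-level `name` appears before `author.name`, as it does in the manifest example.

```bash
# Hypothetical helper: prints the first "name" value in plugin.json.
# Assumption: the top-level name comes before author.name.
plugin_name() {
  grep -o '"name"[[:space:]]*:[[:space:]]*"[^"]*"' \
    "$1/.claude-plugin/plugin.json" | head -n 1 | cut -d'"' -f4
}

# Hypothetical helper: zips the plugin in /tmp/, then copies it to the outputs folder.
package_plugin() {
  src="$1"
  out_dir="$2"
  name="$(plugin_name "$src")"
  if [ -z "$name" ]; then
    echo "plugin.json has no name" >&2
    return 1
  fi

  archive="/tmp/$name.plugin"
  rm -f "$archive"  # zip would otherwise update the old archive in place

  # The subshell keeps the cd from changing the caller's working directory.
  (cd "$src" && zip -qr "$archive" . -x "*.DS_Store") &&
    cp "$archive" "$out_dir/$name.plugin"
}

# Usage: package_plugin /path/to/plugin-dir /path/to/outputs
```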

The `.plugin` file will appear in the chat as a rich preview where the user can browse the files and accept the plugin by pressing a button.
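
The manual checks in step 3 can be sketched as a script for cases where `claude plugin validate` is unavailable. All helper names and the PASS/FAIL wording are hypothetical and do not reproduce the CLI's output. It assumes `python3` is on the `PATH` for JSON parsing and that the top-level `name` is the first `name` key in the manifest.

```bash
# Hypothetical helper: runs a command silently and reports the result.
check() {
  label="$1"
  shift
  if "$@" >/dev/null 2>&1; then
    echo "PASS: $label"
  else
    echo "FAIL: $label"
    failures=$((failures + 1))
  fi
}

# Assumption: the first "name" key in the file is the plugin name.
name_is_kebab() {
  grep -o '"name"[[:space:]]*:[[:space:]]*"[^"]*"' "$1" | head -n 1 |
    cut -d'"' -f4 | LC_ALL=C grep -Eq '^[a-z0-9]+(-[a-z0-9]+)*$'
}

# Succeeds when the directory holds at least one .md file.
has_markdown() {
  find "$1" -name '*.md' | grep -q .
}

# Returns nonzero if any check failed.
check_plugin() {
  dir="$1"
  manifest="$dir/.claude-plugin/plugin.json"
  failures=0

  check "manifest exists" test -f "$manifest"
  # Assumption: python3 is available; without it the JSON checks report FAIL.
  check "manifest is valid JSON" python3 -m json.tool "$manifest"
  check "name is kebab-case" name_is_kebab "$manifest"

  for skill in "$dir"/skills/*/; do
    [ -d "$skill" ] || continue
    check "skill $(basename "$skill") has SKILL.md" test -f "${skill}SKILL.md"
  done

  for sub in agents commands; do
    [ -d "$dir/$sub" ] || continue
    check "$sub/ contains .md files" has_markdown "$dir/$sub"
  done

  if [ -d "$dir/hooks" ]; then
    check "hooks.json is valid JSON" python3 -m json.tool "$dir/hooks/hooks.json"
  fi

  [ "$failures" -eq 0 ]
}

# Usage: check_plugin /path/to/plugin-dir
```

The script only inspects the default locations; custom component paths listed in the manifest still need a separate look.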

## Best Practices

- **Start small**: Begin with the minimum viable set of components. A plugin with one well-crafted skill is more useful than one with five half-baked components.
- **Progressive disclosure for skills**: Core knowledge in SKILL.md, detailed reference material in `references/`, working examples in `examples/`.
- **Clear trigger phrases**: Skill descriptions should include specific phrases users would say. Agent descriptions should include `<example>` blocks.
- **Skills are for Claude**: Write skill body content as instructions for Claude to follow, not documentation for the user to read.
- **Imperative writing style**: Use verb-first instructions in skills ("Parse the config file," not "You should parse the config file").
- **Portability**: Always use `${CLAUDE_PLUGIN_ROOT}` for intra-plugin paths, never hardcoded paths.
- **Security**: Use environment variables for credentials, HTTPS for remote servers, least-privilege tool access.
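
The portability and HTTPS practices lend themselves to a rough scan, sketched here. The helper `scan_plugin_configs` is hypothetical, and its patterns are heuristics: they assume a hardcoded path starts with `/` or `~` right after a quote or a space.

```bash
# Hypothetical helper: prints config lines that look like a hardcoded path
# (assumed pattern: "/" or "~" after a quote or whitespace) or a plain http:// URL.
scan_plugin_configs() {
  for config in "$1/.mcp.json" "$1/hooks/hooks.json"; do
    [ -f "$config" ] || continue
    grep -HnE '["[:space:]][/~]|"http://' "$config" || true
  done
}

# Usage: scan_plugin_configs /path/to/plugin-dir
```

Review each hit by hand, since a local address such as `http://localhost` is flagged too. The scan does not look for embedded credentials.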

## Additional Resources

- **`references/component-schemas.md`** — Detailed format specifications for every component type (skills, agents, hooks, MCP, legacy commands, CONNECTORS.md)
- **`references/example-plugins.md`** — Three complete example plugin structures at different complexity levels
