# Component Schemas

Detailed format specifications for every plugin component type. Consult this file when implementing components in Phase 4.

## Skills

**Location**: `skills/skill-name/SKILL.md`
**Format**: Markdown with YAML frontmatter

### Frontmatter Fields

| Field         | Required | Type   | Description                                             |
| ------------- | -------- | ------ | ------------------------------------------------------- |
| `name`        | Yes      | String | Skill identifier (lowercase, hyphens; matches dir name) |
| `description` | Yes      | String | Third-person description with trigger phrases           |
| `metadata`    | No       | Map    | Arbitrary key-value pairs (e.g., `version`, `author`)   |
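
A minimal sketch of how these field rules could be checked, assuming the frontmatter is already parsed into a dict. The function name is hypothetical, and allowing digits in skill names is an assumption.

```python
import re
from pathlib import PurePosixPath

# Assumption: digits are allowed alongside lowercase letters and hyphens.
SKILL_NAME = re.compile(r"[a-z0-9]+(-[a-z0-9]+)*")


def check_skill_frontmatter(skill_md_path: str, frontmatter: dict) -> list:
    """Hypothetical helper: return a list of problems (empty when valid)."""
    errors = []

    # `name` and `description` are required strings.
    for field in ("name", "description"):
        if not isinstance(frontmatter.get(field), str):
            errors.append(f"{field}: required string")

    name = frontmatter.get("name")
    if isinstance(name, str):
        if not SKILL_NAME.fullmatch(name):
            errors.append("name: use lowercase words separated by hyphens")
        # The name must equal the directory that contains SKILL.md.
        if name != PurePosixPath(skill_md_path).parent.name:
            errors.append("name: must match the directory name")

    # `metadata` is optional, but must be a map when present.
    if not isinstance(frontmatter.get("metadata", {}), dict):
        errors.append("metadata: must be a map")

    return errors
```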

### Example Skill

```yaml
---
name: api-design
description: >
  This skill should be used when the user asks to "design an API",
  "create API endpoints", "review API structure", or needs guidance
  on REST API best practices, endpoint naming, or request/response design.
metadata:
  version: "0.1.0"
---
```

### Writing Style Rules

- **Frontmatter description**: Third-person ("This skill should be used when..."), with specific trigger phrases in quotes.
- **Body**: Imperative/infinitive form ("Parse the config file," not "You should parse the config file").
- **Length**: Keep SKILL.md body under 3,000 words (ideally 1,500-2,000). Move detailed content to `references/`.
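
The length rule can be checked with a small sketch like this one. Both function names are hypothetical, and counting whitespace-separated tokens as words is an assumption.

```python
def body_word_count(skill_md: str) -> int:
    """Hypothetical helper: count words in SKILL.md, excluding frontmatter."""
    lines = skill_md.splitlines()
    if lines and lines[0] == "---":
        # Skip past the closing delimiter (raises ValueError if it is missing).
        lines = lines[lines.index("---", 1) + 1:]
    # Assumption: a "word" is any whitespace-separated token.
    return len(" ".join(lines).split())


def length_verdict(words: int) -> str:
    """Hypothetical helper: map a word count to the length guideline."""
    if words >= 3000:
        return "too long: move detail to references/"
    if 1500 <= words <= 2000:
        return "ideal"
    return "acceptable"
```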

### Skill Directory Structure

```
skill-name/
├── SKILL.md              # Core knowledge (required)
├── references/           # Detailed docs loaded on demand
│   ├── patterns.md
│   └── advanced.md
├── examples/             # Working code examples
│   └── sample-config.json
└── scripts/              # Utility scripts
    └── validate.sh
```

### Progressive Disclosure Levels

1. **Metadata** (always in context): name + description (~100 words)
2. **SKILL.md body** (when skill triggers): core knowledge (<5k words)
3. **Bundled resources** (as needed): references, examples, scripts (unlimited)
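
One way to picture the three levels is as progressively more expensive reads. This is an illustrative model with a hypothetical `Skill` class, not the host's actual loader.

```python
from pathlib import Path


class Skill:
    """Hypothetical model of progressive disclosure."""

    def __init__(self, root: str, name: str, description: str):
        self.root = Path(root)
        self.name = name
        self.description = description

    def metadata(self) -> str:
        # Level 1: held in memory, so no file read is needed.
        return f"{self.name}: {self.description}"

    def body(self) -> str:
        # Level 2: read SKILL.md only when the skill triggers.
        text = (self.root / "SKILL.md").read_text(encoding="utf-8")
        # Assumption: the file opens with frontmatter closed by a "---" line.
        return text.partition("\n---\n")[2]

    def resource(self, relative_path: str) -> str:
        # Level 3: read a single bundled file on demand.
        return (self.root / relative_path).read_text(encoding="utf-8")
```

Because only level 1 is always in context, the trigger phrases belong in the description rather than the body.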

## Agents

**Location**: `agents/agent-name.md`
**Format**: Markdown with YAML frontmatter

### Frontmatter Fields

| Field         | Required | Type   | Description                                         |
| ------------- | -------- | ------ | --------------------------------------------------- |
| `name`        | Yes      | String | Lowercase, hyphens, 3-50 chars                      |
| `description` | Yes      | String | Triggering conditions with `<example>` blocks       |
| `model`       | Yes      | String | `inherit`, `sonnet`, `opus`, or `haiku`             |
| `color`       | Yes      | String | `blue`, `cyan`, `green`, `yellow`, `magenta`, `red` |
| `tools`       | No       | Array  | Restricts the agent to the listed tools             |
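
A minimal sketch of a check for these fields, assuming the frontmatter is already parsed into a dict. The function name is hypothetical; the allowed values come from the table.

```python
MODELS = {"inherit", "sonnet", "opus", "haiku"}
COLORS = {"blue", "cyan", "green", "yellow", "magenta", "red"}


def check_agent_frontmatter(frontmatter: dict) -> list:
    """Hypothetical helper: return a list of problems (empty when valid)."""
    # All four required fields must be strings.
    errors = [
        f"{field}: required string"
        for field in ("name", "description", "model", "color")
        if not isinstance(frontmatter.get(field), str)
    ]
    if errors:
        return errors

    if "<example>" not in frontmatter["description"]:
        errors.append("description: add at least one <example> block")
    if frontmatter["model"] not in MODELS:
        errors.append("model: unknown value")
    if frontmatter["color"] not in COLORS:
        errors.append("color: unknown value")
    # `tools` is optional, but must be an array when present.
    if not isinstance(frontmatter.get("tools", []), list):
        errors.append("tools: must be an array")
    return errors
```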

### Example Agent

```markdown
---
name: code-reviewer
description: |
  Use this agent when the user asks for a thorough code review or wants detailed analysis of code quality, security, and best practices.

  <example>
  Context: User has just written a new module
  user: "Can you do a deep review of this code?"
  assistant: "I'll use the code-reviewer agent to provide a thorough analysis."
  <commentary>
  User explicitly requested a detailed review, which matches this agent's specialty.
  </commentary>
  </example>

  <example>
  Context: User is about to merge a PR
  user: "Review this before I merge"
  assistant: "Let me run a comprehensive review using the code-reviewer agent."
  <commentary>
  Pre-merge review benefits from the agent's structured analysis process.
  </commentary>
  </example>

model: inherit
color: blue
tools: ["Read", "Grep", "Glob"]
---

You are a code review specialist focused on identifying issues across security, performance, maintainability, and correctness.

**Your Core Responsibilities:**

1. Analyze code structure and organization
2. Identify security vulnerabilities
3. Flag performance concerns
4. Check adherence to best practices

**Analysis Process:**

1. Read all files in scope
2. Identify patterns and anti-patterns
3. Categorize findings by severity
4. Provide specific remediation suggestions

**Output Format:**
Present findings grouped by severity (Critical, Warning, Info) with:

- File path and line number
- Description of the issue
- Suggested fix
```

### Agent Naming Rules

- 3-50 characters
- Lowercase letters, numbers, hyphens only
- Must start and end with a letter or number
- No underscores, spaces, or special characters
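
These rules can be expressed as a single regular expression. A minimal sketch, with a hypothetical function name:

```python
import re

# First and last characters are alphanumeric; the 1-48 characters between
# them may also be hyphens, which gives a total length of 3-50.
AGENT_NAME = re.compile(r"[a-z0-9][a-z0-9-]{1,48}[a-z0-9]")


def is_valid_agent_name(name: str) -> bool:
    """Hypothetical helper: True when `name` satisfies all naming rules."""
    return AGENT_NAME.fullmatch(name) is not None
```

For example, `code-reviewer` passes, while `code_reviewer` and `-reviewer` fail.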

### Color Guidelines

- Blue/Cyan: Analysis, review
- Green: Success-oriented tasks
- Yellow: Caution, validation
- Red: Critical, security
- Magenta: Creative, generation

## Hooks

**Location**: `hooks/hooks.json`
**Format**: JSON

### Available Events

| Event              | When it fires                   |
| ------------------ | ------------------------------- |
| `PreToolUse`       | Before a tool call executes     |
| `PostToolUse`      | After a tool call completes     |
| `Stop`             | When Claude finishes a response |
| `SubagentStop`     | When a subagent finishes        |
| `SessionStart`     | When a session begins           |
| `SessionEnd`       | When a session ends             |
| `UserPromptSubmit` | When the user sends a message   |
| `PreCompact`       | Before context compaction       |
| `Notification`     | When a notification fires       |

### Hook Types

**Prompt-based** (recommended for complex logic):

```json
{
  "type": "prompt",
  "prompt": "Evaluate whether this file write follows project conventions: $TOOL_INPUT",
  "timeout": 30
}
```

Supported events: Stop, SubagentStop, UserPromptSubmit, PreToolUse.

**Command-based** (deterministic checks):

```json
{
  "type": "command",
  "command": "bash ${CLAUDE_PLUGIN_ROOT}/hooks/scripts/validate.sh",
  "timeout": 60
}
```
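
A minimal sketch that checks whether a hook type is valid for an event. The function name is hypothetical, and it assumes command hooks work on every event in the table.

```python
ALL_EVENTS = {
    "PreToolUse", "PostToolUse", "Stop", "SubagentStop", "SessionStart",
    "SessionEnd", "UserPromptSubmit", "PreCompact", "Notification",
}
PROMPT_EVENTS = {"Stop", "SubagentStop", "UserPromptSubmit", "PreToolUse"}


def hook_allowed(event: str, hook: dict) -> bool:
    """Hypothetical helper: True when `hook` can be attached to `event`."""
    if hook.get("type") == "prompt":
        return event in PROMPT_EVENTS and "prompt" in hook
    if hook.get("type") == "command":
        # Assumption: command hooks have no event restriction.
        return event in ALL_EVENTS and "command" in hook
    return False
```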

### Example hooks.json

```json
{
  "PreToolUse": [
    {
      "matcher": "Write|Edit",
      "hooks": [
        {
          "type": "prompt",
          "prompt": "Check that this file write follows project coding standards. If it violates standards, explain why and block.",
          "timeout": 30
        }
      ]
    }
  ],
  "SessionStart": [
    {
      "matcher": "",
      "hooks": [
        {
          "type": "command",
          "command": "cat ${CLAUDE_PLUGIN_ROOT}/context/project-context.md",
          "timeout": 10
        }
      ]
    }
  ]
}
```
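
The `matcher` field selects which hooks run. A rough model: `"*"`, an empty matcher or an omitted one matches everything; a matcher made of only letters, digits, `_`, `-`, spaces, `,` and `|` is an exact name or a list of exact names separated by `|` or `,`; any other matcher is an unanchored JavaScript regular expression, approximated here with Python's `re` (the function name is hypothetical):

```python
import re

EXACT = re.compile(r"[A-Za-z0-9_\- ,|]+")


def hooks_for(entries: list, tool_name: str) -> list:
    """Hypothetical helper: collect hooks from one event's matcher entries."""
    selected = []
    for entry in entries:
        matcher = entry.get("matcher", "")
        if matcher in ("", "*"):
            matched = True  # Match all.
        elif EXACT.fullmatch(matcher):
            # Exact name, or exact names separated by | or ,
            matched = tool_name in [name.strip() for name in re.split(r"[|,]", matcher)]
        else:
            # Unanchored regex: a match anywhere in the name counts.
            matched = re.search(matcher, tool_name) is not None
        if matched:
            selected.extend(entry["hooks"])
    return selected
```

Under these rules, `Write|Edit` selects the hook for `Write` and `Edit` but not for `Read`.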

### Hook Output Format (Command Hooks)

Command hooks write their result to stdout as JSON:

```json
{
  "decision": "block",
  "reason": "File write violates naming convention"
}
```

Decisions: `approve`, `block`, `ask_user` (ask for confirmation).
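
A minimal sketch of a command hook that emits this format. It assumes the hook receives JSON on stdin with the target path at `tool_input.file_path`; the naming convention and function names are hypothetical.

```python
import json
import sys
from pathlib import PurePosixPath


def decide(payload: dict) -> dict:
    """Hypothetical rule: block file names that contain spaces or capitals."""
    # Assumption: the target path arrives as tool_input.file_path.
    path = payload.get("tool_input", {}).get("file_path", "")
    filename = PurePosixPath(path).name
    if " " in filename or filename != filename.lower():
        return {"decision": "block",
                "reason": "File write violates naming convention"}
    return {"decision": "approve"}


def run_hook(stdin=sys.stdin, stdout=sys.stdout) -> None:
    """Read the event payload and write the decision as JSON."""
    json.dump(decide(json.load(stdin)), stdout)
```

Call `run_hook()` at the end of the script, and send any debug output to stderr so stdout stays valid JSON.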

## MCP Servers

**Location**: `.mcp.json` at plugin root
**Format**: JSON

### Server Types

**stdio** (local process):

```json
{
  "mcpServers": {
    "my-server": {
      "command": "node",
      "args": ["${CLAUDE_PLUGIN_ROOT}/servers/server.js"],
      "env": {
        "API_KEY": "${API_KEY}"
      }
    }
  }
}
```

**SSE** (remote server, server-sent events transport):

```json
{
  "mcpServers": {
    "asana": {
      "type": "sse",
      "url": "https://mcp.asana.com/sse"
    }
  }
}
```

**HTTP** (remote server, streamable HTTP transport):

```json
{
  "mcpServers": {
    "api-service": {
      "type": "http",
      "url": "https://api.example.com/mcp",
      "headers": {
        "Authorization": "Bearer ${API_TOKEN}"
      }
    }
  }
}
```

### Environment Variable Expansion

All MCP configs support `${VAR_NAME}` substitution:

- `${CLAUDE_PLUGIN_ROOT}`: the plugin's root directory (always use it for paths inside the plugin so they stay portable)
- `${ANY_ENV_VAR}`: any variable from the user's environment

Document all required environment variables in the plugin README.
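
A minimal sketch of the substitution, plus a helper that lists the variables to document. Both function names are hypothetical.

```python
import json
import re

VAR = re.compile(r"\$\{([A-Za-z_][A-Za-z0-9_]*)\}")


def expand(value, env: dict):
    """Hypothetical helper: substitute ${VAR_NAME} in every nested string value."""
    if isinstance(value, str):
        return VAR.sub(lambda m: env[m.group(1)], value)
    if isinstance(value, list):
        return [expand(item, env) for item in value]
    if isinstance(value, dict):
        return {key: expand(item, env) for key, item in value.items()}
    return value  # Numbers, booleans, and null pass through unchanged.


def required_vars(config: dict) -> list:
    """Hypothetical helper: user variables the README should document."""
    return sorted(set(VAR.findall(json.dumps(config))) - {"CLAUDE_PLUGIN_ROOT"})
```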

### Directory Servers Without a URL

Some MCP directory entries have no `url` because their endpoint is dynamic. A plugin can reference such a server by **name** instead: if the server name in the plugin's MCP config matches the directory entry's name, it counts as a URL match.

## Commands (Legacy)

> **Prefer `skills/*/SKILL.md` for new plugins.** The Cowork UI now presents commands and skills as a single "Skills" concept. The `commands/` format still works, but only use it if you specifically need the single-file format with `$ARGUMENTS`/`$1` substitution and inline bash execution.

**Location**: `commands/command-name.md`
**Format**: Markdown with optional YAML frontmatter

### Frontmatter Fields

| Field           | Required | Type            | Description                                         |
| --------------- | -------- | --------------- | --------------------------------------------------- |
| `description`   | No       | String          | Brief description shown in `/help` (under 60 chars) |
| `allowed-tools` | No       | String or Array | Tools the command can use                           |
| `model`         | No       | String          | Model override: `sonnet`, `opus`, `haiku`           |
| `argument-hint` | No       | String          | Documents expected arguments for autocomplete       |

### Example Command

```markdown
---
description: Review code for security issues
allowed-tools: Read, Grep, Bash(git:*)
argument-hint: [file-path]
---

Review @$1 for security vulnerabilities including:

- SQL injection
- XSS attacks
- Authentication bypass
- Insecure data handling

Provide specific line numbers, severity ratings, and remediation suggestions.
```

### Key Rules

- Commands are instructions FOR Claude, not messages for the user. Write them as directives.
- `$ARGUMENTS` captures all arguments as a single string; `$1`, `$2`, `$3` capture positional arguments.
- `@path` syntax includes file contents in the command context.
- `!` followed by a backtick-quoted command runs that bash command inline to add dynamic context (e.g., `` !`git diff --name-only` ``).
- Use `${CLAUDE_PLUGIN_ROOT}` to reference plugin files portably.
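
A rough model of the argument substitution rule. The function name is hypothetical.

```python
import re

TOKEN = re.compile(r"\$(ARGUMENTS|[1-3])")


def substitute_args(body: str, raw_args: str, positional: list) -> str:
    """Hypothetical helper: fill $ARGUMENTS and $1, $2, $3 in a command body."""

    def replace(match):
        key = match.group(1)
        if key == "ARGUMENTS":
            return raw_args
        index = int(key) - 1  # $1 is the first argument.
        return positional[index]

    return TOKEN.sub(replace, body)
```

With the argument `src/app.py` (a hypothetical path), `Review @$1` becomes `Review @src/app.py`.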

### allowed-tools Patterns

```yaml
# Specific tools
allowed-tools: Read, Write, Edit, Bash(git:*)

# Bash with specific commands only
allowed-tools: Bash(npm:*), Read

# MCP tools (specific)
allowed-tools: ["mcp__plugin_name_server__tool_name"]
```
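
Because the field accepts either a string or an array, tooling may want to normalize it to one form. A minimal sketch with a hypothetical function name, assuming no tool pattern contains a comma:

```python
def normalize_allowed_tools(value) -> list:
    """Hypothetical helper: return allowed-tools as a list of patterns."""
    if isinstance(value, str):
        # Assumption: commas appear only between patterns, never inside one.
        value = value.split(",")
    # Trim whitespace and drop empty entries.
    return [tool.strip() for tool in value if tool.strip()]
```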

## CONNECTORS.md

**Location**: Plugin root
**When to create**: When the plugin references external tools by category rather than by specific product

### Format

```markdown
# Connectors

## How tool references work

Plugin files use `~~category` as a placeholder for whatever tool the user
connects in that category. For example, `~~project tracker` might mean
Asana, Linear, Jira, or any other project tracker with an MCP server.

Plugins are tool-agnostic — they describe workflows in terms of categories
rather than specific products.

## Connectors for this plugin

| Category        | Placeholder         | Included servers | Other options            |
| --------------- | ------------------- | ---------------- | ------------------------ |
| Chat            | `~~chat`            | Slack            | Microsoft Teams, Discord |
| Project tracker | `~~project tracker` | Linear           | Asana, Jira, Monday      |
```

### Using ~~ Placeholders

In plugin files (skills, agents), reference tools generically:

```markdown
Check ~~project tracker for open tickets assigned to the user.
Post a summary to ~~chat in the team channel.
```

During customization (via the cowork-plugin-customizer skill), these placeholders are replaced with specific tool names.
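
A minimal sketch of that replacement as plain text substitution. The function name is hypothetical, and this is an illustration rather than how the customizer skill necessarily works.

```python
def fill_placeholders(text: str, tools: dict) -> str:
    """Hypothetical helper: swap each ~~category for the chosen tool name."""
    # Replace longer categories first so one that is a prefix of another
    # (e.g. a hypothetical "project" vs. "project tracker") cannot clobber it.
    for category in sorted(tools, key=len, reverse=True):
        text = text.replace("~~" + category, tools[category])
    return text
```

With `{"chat": "Slack"}`, `Post a summary to ~~chat` becomes `Post a summary to Slack`.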

## README.md

Every plugin should include a README with:

1. **Overview**: what the plugin does
2. **Components**: list of skills, agents, hooks, and MCP servers
3. **Setup**: required environment variables or configuration
4. **Usage**: how to trigger each skill
5. **Customization**: a pointer to CONNECTORS.md, if the plugin has one
