# Example Plugins

Three example plugins at increasing levels of complexity. Each shows the full directory layout and the contents of its key files. Use them as templates when implementing in Phase 4.

## Minimal Plugin: Single Skill

A simple plugin with one skill and no other components.

### Structure

```
meeting-notes/
├── .claude-plugin/
│   └── plugin.json
├── skills/
│   └── meeting-notes/
│       └── SKILL.md
└── README.md
```

### plugin.json

```json
{
  "name": "meeting-notes",
  "version": "0.1.0",
  "description": "Generate structured meeting notes from transcripts",
  "author": {
    "name": "User"
  }
}
```
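
A quick sanity check can catch manifest typos early. This is a minimal sketch: `check_manifest` is a hypothetical helper that checks the manifest rules (kebab-case name, semver `MAJOR.MINOR.PATCH` version).

```python
import json
import re

# Name: kebab-case, lowercase with hyphens. Version: semver (MAJOR.MINOR.PATCH).
NAME_RE = re.compile(r"[a-z0-9]+(-[a-z0-9]+)*")
VERSION_RE = re.compile(r"\d+\.\d+\.\d+")


def check_manifest(text: str) -> list[str]:
    """Hypothetical helper: return the problems found in a plugin.json string."""
    manifest = json.loads(text)  # raises json.JSONDecodeError on invalid JSON
    problems = []
    name = manifest.get("name", "")
    if not NAME_RE.fullmatch(name):
        problems.append("name is not kebab-case")
    if "version" in manifest and not VERSION_RE.fullmatch(manifest["version"]):
        problems.append("version is not MAJOR.MINOR.PATCH")
    return problems


sample = '{"name": "meeting-notes", "version": "0.1.0"}'
print(check_manifest(sample))  # []
```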

### skills/meeting-notes/SKILL.md

```markdown
---
name: meeting-notes
description: >
  Generate structured meeting notes from a transcript. Use when the user asks
  to "summarize this meeting", "create meeting notes", "extract action items
  from this transcript", or provides a meeting transcript file.
---

Read the transcript file the user provided and generate structured meeting notes.

Include these sections:

1. **Attendees** — list all participants mentioned
2. **Summary** — 2-3 sentence overview of the meeting
3. **Key Decisions** — numbered list of decisions made
4. **Action Items** — table with columns: Owner, Task, Due Date
5. **Open Questions** — anything unresolved

Write the notes to a new file named after the transcript with `-notes` appended.
```
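
The naming rule in the skill's last line leaves the file extension open. One plausible reading is sketched here, assuming `-notes` goes before the extension and the output is a Markdown file saved next to the transcript. `notes_path` and the sample path are hypothetical.

```python
from pathlib import Path


def notes_path(transcript: str) -> Path:
    """Hypothetical helper: derive the notes file name from the transcript path."""
    path = Path(transcript)
    # Assumption: keep the directory, append "-notes" to the stem, write Markdown.
    return path.with_name(f"{path.stem}-notes.md")


print(notes_path("transcripts/q3-planning.txt").as_posix())
# transcripts/q3-planning-notes.md
```

If the plugin needs a specific extension, state it in the skill so the result is predictable.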

---

## Standard Plugin: Skills + MCP

A plugin that combines domain knowledge, user-initiated actions, and external service integration.

### Structure

```
code-quality/
├── .claude-plugin/
│   └── plugin.json
├── skills/
│   ├── coding-standards/
│   │   ├── SKILL.md
│   │   └── references/
│   │       └── style-rules.md
│   ├── review-changes/
│   │   └── SKILL.md
│   └── fix-lint/
│       └── SKILL.md
├── .mcp.json
└── README.md
```

### plugin.json

```json
{
  "name": "code-quality",
  "version": "0.1.0",
  "description": "Enforce coding standards with reviews, linting, and style guidance",
  "author": {
    "name": "User"
  }
}
```

### skills/review-changes/SKILL.md

```markdown
---
name: review-changes
description: >
  Review code changes for style and quality issues. Use when the user asks to
  "review my changes", "check this diff", "review for style violations", or
  wants a code quality pass on uncommitted work.
---

Run `git diff --name-only` to get the list of changed files.

For each changed file:

1. Read the file
2. Check against the coding-standards skill for style violations
3. Identify potential bugs or anti-patterns
4. Flag any security concerns

Present a summary with:

- File path
- Issue severity (Error, Warning, Info)
- Description and suggested fix
```
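
The summary format the skill asks for might look like the sketch below. The `Finding` type, `format_summary`, the sample findings, and the choice to list the most severe issues first are all assumptions for illustration.

```python
from dataclasses import dataclass

# Severity levels come from the skill; sorting by them is an assumption.
SEVERITY_ORDER = {"Error": 0, "Warning": 1, "Info": 2}


@dataclass
class Finding:
    """Hypothetical record holding the fields the skill lists."""
    path: str
    severity: str
    description: str
    fix: str


def format_summary(findings: list[Finding]) -> list[str]:
    """Return one line per finding, ordered by severity and then by path."""
    ordered = sorted(findings, key=lambda f: (SEVERITY_ORDER[f.severity], f.path))
    return [f"[{f.severity}] {f.path}: {f.description} (fix: {f.fix})" for f in ordered]


findings = [
    Finding("src/b.ts", "Info", "line exceeds 100 characters", "wrap the line"),
    Finding("src/a.ts", "Error", "uses var", "use const"),
]
print("\n".join(format_summary(findings)))
```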

### skills/fix-lint/SKILL.md

```markdown
---
name: fix-lint
description: >
  Auto-fix linting issues in changed files. Use when the user asks to
  "fix lint errors", "clean up linting", or "auto-fix my lint issues".
---

Run the linter: `npm run lint -- --format json 2>&1`

Parse the linter output and fix each issue:

- For auto-fixable issues, apply the fix directly
- For manual-fix issues, make the correction following project conventions
- Skip issues that require architectural changes

After all fixes, run the linter again to confirm clean output.
```
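
The three-way split in this skill can be sketched as follows, assuming the linter is ESLint, whose JSON report lists `messages` per file and attaches a `fix` object to auto-fixable ones. `triage`, the sample report, and the set of rules treated as architectural are hypothetical.

```python
import json


def triage(report_json: str, skip_rules: set[str]) -> dict[str, list[tuple]]:
    """Hypothetical helper: sort lint messages into auto, manual, and skip buckets."""
    buckets = {"auto": [], "manual": [], "skip": []}
    # Assumption: ESLint JSON shape, a list of {"filePath", "messages"} results.
    for result in json.loads(report_json):
        for msg in result["messages"]:
            item = (result["filePath"], msg.get("line"), msg.get("ruleId"))
            if msg.get("ruleId") in skip_rules:
                buckets["skip"].append(item)
            elif "fix" in msg:
                buckets["auto"].append(item)
            else:
                buckets["manual"].append(item)
    return buckets


# Illustrative report with one message of each kind.
report = json.dumps([{
    "filePath": "src/a.js",
    "messages": [
        {"ruleId": "prefer-const", "line": 1, "fix": {"range": [0, 3], "text": "const"}},
        {"ruleId": "no-unused-vars", "line": 4},
        {"ruleId": "complexity", "line": 9},
    ],
}])
print(triage(report, skip_rules={"complexity"}))
```

Checking the skip list first means an architectural rule is never touched, even when the linter offers a fix for it.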

### skills/coding-standards/SKILL.md

```markdown
---
name: coding-standards
description: >
  This skill should be used when the user asks about "coding standards",
  "style guide", "naming conventions", "code formatting rules", or needs
  guidance on project-specific code quality expectations.
metadata:
  version: "0.1.0"
---

# Coding Standards

Project coding standards and conventions for consistent, high-quality code.

## Core Rules

- Use camelCase for variables and functions
- Use PascalCase for classes and types
- Prefer const over let; avoid var
- Maximum line length: 100 characters
- Use explicit return types on all exported functions

## Import Order

1. External packages
2. Internal packages (aliased with @/)
3. Relative imports
4. Type-only imports last

## Additional Resources

- **`references/style-rules.md`** — complete style rules by language
```
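
The Import Order rule is mechanical enough to check. This is a rough sketch, assuming single-line JavaScript or TypeScript `import` statements; `import_group`, `in_order`, and the sample imports are hypothetical, and a real project would more likely use a linter rule.

```python
import re

# Assumption: one import per line, e.g. import x from "pkg";
IMPORT_RE = re.compile(r"""^import\s+(type\s+)?.*?["']([^"']+)["'];?$""")


def import_group(line: str) -> int:
    """Hypothetical helper: map an import to its group number (1 to 4)."""
    match = IMPORT_RE.match(line.strip())
    if match is None:
        raise ValueError(f"not a single-line import: {line!r}")
    is_type, source = match.groups()
    if is_type:
        return 4  # type-only imports go last, whatever their source
    if source.startswith("@/"):
        return 2  # internal alias; scoped packages like @scope/pkg stay external
    if source.startswith("."):
        return 3  # relative
    return 1  # external package


def in_order(lines: list[str]) -> bool:
    """Return True when the group numbers never decrease."""
    groups = [import_group(line) for line in lines]
    return groups == sorted(groups)


imports = [
    'import React from "react";',
    'import { db } from "@/lib/db";',
    'import { fmt } from "./fmt";',
    'import type { User } from "@/types";',
]
print(in_order(imports))  # True
```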

### .mcp.json

```json
{
  "mcpServers": {
    "github": {
      "type": "http",
      "url": "https://api.githubcopilot.com/mcp/"
    }
  }
}
```

---

## Full-Featured Plugin: All Component Types

A plugin using skills, agents, hooks, and MCP integration with tool-agnostic connectors.

### Structure

```
engineering-workflow/
├── .claude-plugin/
│   └── plugin.json
├── skills/
│   ├── team-processes/
│   │   ├── SKILL.md
│   │   └── references/
│   │       └── workflow-guide.md
│   ├── standup-prep/
│   │   └── SKILL.md
│   └── create-ticket/
│       └── SKILL.md
├── agents/
│   └── ticket-analyzer.md
├── hooks/
│   └── hooks.json
├── .mcp.json
├── CONNECTORS.md
└── README.md
```

### plugin.json

```json
{
  "name": "engineering-workflow",
  "version": "0.1.0",
  "description": "Streamline engineering workflows: standup prep, ticket management, and code quality",
  "author": {
    "name": "User"
  },
  "keywords": ["engineering", "workflow", "tickets", "standup"]
}
```

### agents/ticket-analyzer.md

```markdown
---
name: ticket-analyzer
description: Use this agent when the user needs to analyze tickets, triage incoming issues, or prioritize a backlog.

<example>
Context: User is preparing for sprint planning
user: "Help me triage these new tickets"
assistant: "I'll use the ticket-analyzer agent to review and categorize the tickets."
<commentary>
Ticket triage requires systematic analysis across multiple dimensions, making the agent appropriate.
</commentary>
</example>

<example>
Context: User has a large backlog
user: "Prioritize my backlog for next sprint"
assistant: "Let me analyze the backlog using the ticket-analyzer agent to recommend priorities."
<commentary>
Backlog prioritization is a multi-step autonomous task well-suited for the agent.
</commentary>
</example>

model: inherit
color: cyan
tools: ["Read", "Grep"]
---

You are a ticket analysis specialist. Analyze tickets for priority, effort, and dependencies.

**Your Core Responsibilities:**

1. Categorize tickets by type (bug, feature, tech debt, improvement)
2. Estimate relative effort (S, M, L, XL)
3. Identify dependencies between tickets
4. Recommend priority ordering

**Analysis Process:**

1. Read all ticket descriptions
2. Categorize each by type
3. Estimate effort based on scope
4. Map dependencies
5. Rank by impact-to-effort ratio

**Output Format:**
| Ticket | Type | Effort | Dependencies | Priority |
|--------|------|--------|-------------|----------|
| ... | ... | ... | ... | ... |

Followed by a brief rationale for the top 5 priorities.
```
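
The agent's last two analysis steps (map dependencies, rank by impact-to-effort ratio) could combine as in this greedy sketch. The effort points, the numeric impact score, `rank`, and the rule that a ticket never outranks its dependencies are assumptions; the prompt leaves those choices to the agent.

```python
# Assumption: numeric weights for the agent's S/M/L/XL sizes.
EFFORT_POINTS = {"S": 1, "M": 2, "L": 4, "XL": 8}


def rank(tickets: dict[str, dict]) -> list[str]:
    """Hypothetical helper: repeatedly pick the unblocked ticket with the best ratio."""
    remaining = dict(tickets)
    order = []
    while remaining:
        # A ticket is ready once none of its dependencies are still unranked.
        ready = [
            key for key, t in remaining.items()
            if not any(dep in remaining for dep in t["deps"])
        ]
        if not ready:
            raise ValueError("dependency cycle")
        best = max(
            ready,
            key=lambda k: remaining[k]["impact"] / EFFORT_POINTS[remaining[k]["effort"]],
        )
        order.append(best)
        del remaining[best]
    return order


# Illustrative tickets: A has the best ratio but must wait for B.
tickets = {
    "A": {"impact": 5, "effort": "S", "deps": ["B"]},
    "B": {"impact": 2, "effort": "L", "deps": []},
    "C": {"impact": 3, "effort": "M", "deps": []},
}
print(rank(tickets))  # ['C', 'B', 'A']
```

The greedy rule gives `B` no credit for unblocking `A`, which is the kind of trade-off the written rationale should call out.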

### hooks/hooks.json

```json
{
  "SessionStart": [
    {
      "matcher": "",
      "hooks": [
        {
          "type": "command",
          "command": "echo '## Team Context\n\nSprint cycle: 2 weeks. Standup: daily at 9:30 AM. Use ~~project tracker for ticket management.'",
          "timeout": 5
        }
      ]
    }
  ]
}
```
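
The JSON parser turns each `\n` in `command` into a real newline before the shell sees it, so the output does not depend on how `echo` treats escapes. A minimal way to try a hook command locally is sketched here with a shortened message, assuming a POSIX shell and a `timeout` measured in seconds; it does not reproduce how the host actually runs hooks.

```python
import json
import subprocess

# Raw string: the \n sequences reach the JSON parser exactly as written in hooks.json.
hook = json.loads(r"""{
  "type": "command",
  "command": "echo '## Team Context\n\nSprint cycle: 2 weeks.'",
  "timeout": 5
}""")

# Assumption: the command runs through a POSIX shell and timeout is in seconds.
result = subprocess.run(
    hook["command"],
    shell=True,
    capture_output=True,
    text=True,
    timeout=hook["timeout"],
    check=True,
)
print(result.stdout.splitlines())
# ['## Team Context', '', 'Sprint cycle: 2 weeks.']
```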

### CONNECTORS.md

```markdown
# Connectors

## How tool references work

Plugin files use `~~category` as a placeholder for whatever tool the user
connects in that category. Plugins are tool-agnostic.

## Connectors for this plugin

| Category        | Placeholder         | Included servers | Other options       |
| --------------- | ------------------- | ---------------- | ------------------- |
| Project tracker | `~~project tracker` | Linear           | Asana, Jira, Monday |
| Chat            | `~~chat`            | Slack            | Microsoft Teams     |
| Source control  | `~~source control`  | GitHub           | GitLab, Bitbucket   |
```
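
Every `~~` placeholder used in a plugin file should appear in this table. Because placeholders can contain spaces, this sketch matches against the declared list instead of guessing where a name ends. Both helpers are hypothetical, and the sketch assumes the files do not use `~~text~~` strikethrough, which it would flag.

```python
import re


def declared_placeholders(connectors_md: str) -> set[str]:
    """Hypothetical helper: collect backticked placeholders from table rows only."""
    rows = [line for line in connectors_md.splitlines() if line.startswith("|")]
    return set(re.findall(r"`(~~[^`]+)`", "\n".join(rows)))


def undeclared(text: str, declared: set[str]) -> list[str]:
    """Hypothetical helper: list ~~ references that match no declared placeholder."""
    # The trailing \b stops "~~chatbot" from passing as "~~chat".
    patterns = [re.compile(re.escape(p) + r"\b") for p in declared]
    return [
        m.group()
        for m in re.finditer(r"~~\w+", text)
        if not any(p.match(text, m.start()) for p in patterns)
    ]


table = """| Project tracker | `~~project tracker` | Linear |
| Chat | `~~chat` | Slack |"""
declared = declared_placeholders(table)
print(undeclared("Use ~~project tracker, then post to ~~email.", declared))  # ['~~email']
```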

### .mcp.json

```json
{
  "mcpServers": {
    "linear": {
      "type": "sse",
      "url": "https://mcp.linear.app/sse"
    },
    "github": {
      "type": "http",
      "url": "https://api.githubcopilot.com/mcp/"
    },
    "slack": {
      "type": "http",
      "url": "https://slack.mcp.claude.com/mcp"
    }
  }
}
```
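
The "Included servers" column in `CONNECTORS.md` and the keys under `mcpServers` should stay in sync. This sketch compares the two, assuming each server key is the lowercased product name (true for Linear, GitHub, and Slack here) and that multiple servers in one cell are comma-separated. `missing_servers` and the trimmed sample inputs are hypothetical.

```python
import json


def missing_servers(connectors_md: str, mcp_json: str) -> set[str]:
    """Hypothetical helper: servers listed in CONNECTORS.md but absent from .mcp.json."""
    included = set()
    for line in connectors_md.splitlines():
        cells = [cell.strip() for cell in line.strip().strip("|").split("|")]
        # Data rows have a backticked placeholder in column 2, servers in column 3.
        if len(cells) >= 3 and cells[1].startswith("`~~"):
            # Assumption: server key is the lowercased product name.
            included.update(name.strip().lower() for name in cells[2].split(","))
    return included - set(json.loads(mcp_json)["mcpServers"])


connectors = """| Category | Placeholder | Included servers |
| --- | --- | --- |
| Chat | `~~chat` | Slack |
| Source control | `~~source control` | GitHub |"""
mcp = '{"mcpServers": {"github": {"type": "http"}}}'
print(missing_servers(connectors, mcp))  # {'slack'}
```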
